---
# generated by https://github.com/hashicorp/terraform-plugin-docs
page_title: "Anthropic Provider"
description: |-
  The Anthropic provider manages resources in your Anthropic organization, such as workspaces and service accounts. It also manages Claude Managed Agents resources, such as agents, environments, and vaults.
---

# Anthropic Provider

-> **Public beta.** This provider is beta pre-release software, provided under your agreement with Anthropic, such as the [Commercial Terms of Service](https://www.anthropic.com/legal/commercial-terms), and the Beta Services section of the [Service Specific Terms](https://www.anthropic.com/legal/service-specific-terms).
As we continue development, there may be breaking changes that require updates to your configuration.
**We'd love your feedback!** Please share any suggestions, bug reports, feature requests, or general thoughts by [filing an issue](https://github.com/anthropics/terraform-provider-anthropic/issues/new).

The Anthropic provider manages resources in your Anthropic organization, such as workspaces and service accounts. It also manages Claude Managed Agents resources, such as agents, environments, and vaults.

For a guided setup, see [Terraform provider](https://platform.claude.com/docs/en/cli-sdks-libraries/sdks/terraform) in the Claude Platform docs.

## Installation

```terraform
terraform {
  required_providers {
    anthropic = {
      source = "anthropics/anthropic"
    }
  }
}
```

You need [Terraform](https://developer.hashicorp.com/terraform/install) 1.0 or later (1.11 or later to set write-only secrets).
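
If your configuration sets write-only secrets, you can have Terraform enforce the 1.11 minimum. This is a minimal sketch. The provider version in the comment is a hypothetical placeholder, not a published release.

```terraform
terraform {
  # Write-only (`_wo`) arguments need Terraform 1.11 or later.
  required_version = ">= 1.11"

  required_providers {
    anthropic = {
      source = "anthropics/anthropic"

      # Hypothetical version: uncomment and replace with a release you have tested.
      # version = "0.0.0"
    }
  }
}
```

An exact `version` keeps `terraform init -upgrade` from selecting a newer release, which can help while the beta may still introduce breaking changes.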

`anthropics/anthropic` is the only official source address for this provider.
A provider runs with access to your Anthropic credentials, and one installed from any other address could read them.

## Example Usage

```terraform
provider "anthropic" {
  # The organization to manage. `ant auth status` shows its ID.
  organization_id = "00000000-0000-0000-0000-000000000000"

  # Optional: also pins the workspace the resources live in.
  # workspace_id = "wrkspc_00000000000000000000000"
}

# A second credential. Set `provider = anthropic.research` on a resource to use it.
provider "anthropic" {
  alias           = "research"
  organization_id = "00000000-0000-0000-0000-000000000000"
  profile         = "research" # ant auth login --profile research
}
```
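
As a sketch of how the `research` alias might be selected, the fragment below assumes the two provider blocks above. The module name and path are hypothetical.

```terraform
# Hypothetical module: its default `anthropic` provider becomes the aliased one.
module "research" {
  source = "./modules/research"

  providers = {
    anthropic = anthropic.research
  }
}
```

Resources and data sources that don't set `provider` keep using the block without an `alias`.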

## Authentication

With the default `platform` (`anthropic`), a provider block uses the first of these credentials that is set:

1. `api_key`, `auth_token`, or `profile` in the block
2. `ANTHROPIC_API_KEY`
3. `ANTHROPIC_AUTH_TOKEN`
4. The [`ant` CLI](https://platform.claude.com/docs/en/cli-sdks-libraries/cli/quickstart) profile named by `ANTHROPIC_PROFILE`
5. Workload identity federation: `ANTHROPIC_FEDERATION_RULE_ID`, `ANTHROPIC_ORGANIZATION_ID`, and `ANTHROPIC_IDENTITY_TOKEN_FILE`. In CI, use a federation profile instead of these variables.
6. The `ant` CLI's active profile
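
Because a credential in the block comes first, setting one explicitly keeps a stray environment variable or active profile from being used. A minimal sketch, assuming Terraform 1.10 or later for ephemeral variables. The variable name is hypothetical.

```terraform
# Hypothetical variable name. Supply it with TF_VAR_anthropic_api_key.
variable "anthropic_api_key" {
  type      = string
  sensitive = true # Redacted in CLI output.
  ephemeral = true # Not written to state or to a saved plan.
}

provider "anthropic" {
  organization_id = "00000000-0000-0000-0000-000000000000"

  # First in the order, so the environment variables and profiles aren't used.
  api_key = var.anthropic_api_key
}
```

An ephemeral value isn't saved in the plan file, so supply it again when you apply a saved plan.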

The credential you need depends on the resource:

| Resources | Credential |
| --- | --- |
| Workspaces, workspace members, external keys, and external storage | A profile with the `org:admin` scope or an Admin API key |
| Organization webhooks | An Admin API key, or a profile with the `org:admin` scope that is tied to the default workspace |
| Service accounts and federation | A profile with the `org:admin` scope |
| Telemetry destinations | A profile with the `org:admin` scope. An Admin API key can read them but can't create, change, or delete them. |
| RBAC, plugin marketplaces, and Claude Tag | An [Enterprise Admin API key](https://platform.claude.com/docs/en/manage-claude/admin-api-keys#create-a-key-for-a-claude-enterprise-organization) with that feature's [scopes](https://platform.claude.com/docs/en/manage-claude/enterprise-admin-api-key-scopes) |
| Claude Managed Agents | An API key or profile for the workspace |
| MCP tunnels and their certificates | A federation profile with the `workspace:manage_tunnels` or `org:admin` scope |
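
A configuration that manages both organization resources and Claude Managed Agents may need two credentials. One way to split them is sketched below. The profile names `admin` and `agents` are hypothetical, and the sketch assumes that `admin` has the `org:admin` scope and `agents` is a profile for the workspace.

```terraform
# Default block: the narrower, workspace-level credential.
provider "anthropic" {
  organization_id = "00000000-0000-0000-0000-000000000000"
  workspace_id    = "wrkspc_01..."
  profile         = "agents" # Hypothetical profile for this workspace.
}

# Aliased block: used only where `provider = anthropic.admin` is set.
provider "anthropic" {
  alias           = "admin"
  organization_id = "00000000-0000-0000-0000-000000000000"
  profile         = "admin" # Hypothetical profile with the org:admin scope.
}
```

Making the narrower credential the default means that a resource gets the admin credential only when it asks for it.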

To set up a profile, a CI pipeline, or several identities, see [Authenticate the Terraform provider](https://platform.claude.com/docs/en/cli-sdks-libraries/sdks/terraform/authentication).
For other kinds of keys and their limits, see [Credentials for each resource](https://platform.claude.com/docs/en/cli-sdks-libraries/sdks/terraform/behavior#credentials-for-each-resource).

## Security

- **State and plans.** Terraform state and plan output contain your configuration in plain text, including system prompts, tool schemas, memory content, and inline skill files. To protect both, see [Manage sensitive data](https://developer.hashicorp.com/terraform/language/manage-sensitive-data).
- **Secrets.** Arguments that end in `_wo`, such as vault credential secrets, are write-only and never stored in state. A saved plan still contains any secret written in your configuration or passed through an ordinary variable, so pass secrets through variables declared with `ephemeral = true`.
- **MCP server URLs.** State contains the MCP server URLs of every agent that Terraform reads, including the agents that `anthropic_beta_agents` lists. Put tokens in a vault credential instead of the URL.
- **Credentials on the machine.** Provisioners, `external` data sources, and other providers can read the Anthropic credentials in your environment and in `~/.config/anthropic`. Run only configurations and modules that you trust.
- **Least privilege.** Prefer workload identity federation or a key scoped to one workspace. With an organization-level credential, pin every module's version, commit `.terraform.lock.hcl`, and review changes to both.
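
The secrets and least-privilege advice might be combined as follows. This is a sketch that assumes Terraform 1.11 or later. The variable name, module address, and version are hypothetical.

```terraform
# Hypothetical variable. Ephemeral values stay out of state and saved plans.
variable "vault_secret" {
  type      = string
  sensitive = true
  ephemeral = true
}

module "vault" {
  # Hypothetical registry module, pinned to one exact version.
  source  = "example-org/vault/anthropic"
  version = "1.2.3"

  # Assumption: the module declares this input with `ephemeral = true`
  # and assigns it only to an argument that ends in `_wo`.
  vault_secret = var.vault_secret
}
```

Terraform rejects an ephemeral value in an ordinary resource argument, so a mistake fails at plan time instead of writing the secret to state.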

## AWS and Google Cloud

Set `platform` to manage resources on Claude Models on Google Cloud (Anthropic managed) or Claude Platform on AWS.
Both platforms need the `workspace_id` of an existing workspace and use your cloud credentials.
On AWS, use an IAM role [limited to the workspaces and actions](https://platform.claude.com/docs/en/api/claude-platform-on-aws-iam-actions#example-policies) that your configuration needs. Allow `aws-external-anthropic:ListModels` so that the provider can check `workspace_id`.
For setup, see [Cloud platforms](https://platform.claude.com/docs/en/cli-sdks-libraries/sdks/terraform/authentication#cloud-platforms).

```terraform
provider "anthropic" {
  platform       = "aws"
  aws_region     = "us-east-1"
  aws_account_id = "123456789012"
  workspace_id   = "wrkspc_01..."
}
```
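
The IAM statement for the `workspace_id` check might look like the sketch below. It covers only `aws-external-anthropic:ListModels`, so the role still needs the actions for the resources you manage. The variable and output names are hypothetical, and the resource ARN is left as an input: take its format from the example policies linked above.

```terraform
# Hypothetical input: the ARN that the statement applies to.
variable "list_models_resource_arn" {
  type = string
}

locals {
  # Allows only the call that the provider uses to check `workspace_id`.
  list_models_policy = jsonencode({
    Version = "2012-10-17"
    Statement = [{
      Effect   = "Allow"
      Action   = ["aws-external-anthropic:ListModels"]
      Resource = var.list_models_resource_arn
    }]
  })
}

# Hypothetical output: policy JSON to attach to the role that runs Terraform.
output "list_models_policy" {
  value = local.list_models_policy
}
```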

```terraform
provider "anthropic" {
  platform             = "google_cloud"
  google_cloud_project = "my-project"
  workspace_id         = "wrkspc_01..."
}
```

For the resources that each platform supports, see [Resources on each cloud platform](https://platform.claude.com/docs/en/cli-sdks-libraries/sdks/terraform/behavior#resources-on-each-cloud-platform).

## Amazon Bedrock

Set `platform = "bedrock"` to manage Claude Managed Agents on Amazon Bedrock.
Only `anthropic_beta_bedrock_agent`, `anthropic_beta_bedrock_memory_store`, `anthropic_beta_bedrock_memory`, and their data sources are available there, and they aren't available on any other platform.

```terraform
provider "anthropic" {
  platform       = "bedrock"
  aws_region     = "us-east-1"
  aws_account_id = "123456789012"
  workspace_id   = "proj_example"
}
```

- **Credentials.** The provider uses `aws_profile` if it's set, or the AWS default credential chain otherwise, and stops if the credentials belong to an account other than `aws_account_id`. Unset `AWS_BEARER_TOKEN_BEDROCK`: Claude Managed Agents doesn't accept an Amazon Bedrock API key, so the provider stops if that variable is set.
- **Availability.** If your AWS account doesn't have Claude Managed Agents in `aws_region`, or the project doesn't exist, a run that reads or deletes a resource stops with `Cannot tell whether the resource exists` and keeps the resource in state.
- **Project.** `workspace_id` is the Amazon Bedrock project ID: `default` or a `proj_...` ID. It defaults to `default`, so adding or removing `workspace_id = "default"` changes nothing. The provider doesn't check that the project exists.
- **Other settings.** `organization_id`, `profile`, `api_key`, `auth_token`, and `base_url` aren't available. The provider ignores `ANTHROPIC_API_KEY`, `ANTHROPIC_AUTH_TOKEN`, and `ANTHROPIC_BASE_URL`, and stops if `ANTHROPIC_BEDROCK_BASE_URL` is set.
- **Unchecked accounts.** With `aws_account_id = "unchecked"`, the provider can't tell whether a resource belongs to another AWS account.
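
For example, a block that uses a named AWS profile and the default project could look like this sketch. The profile name `bedrock-admin` is hypothetical and must resolve to credentials in the listed account.

```terraform
provider "anthropic" {
  platform       = "bedrock"
  aws_region     = "us-east-1"
  aws_account_id = "123456789012"  # The run stops if the profile is for another account.
  aws_profile    = "bedrock-admin" # Hypothetical profile, used instead of the default chain.

  # `workspace_id` is omitted, so the provider uses the `default` project.
}
```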

## Moving resources

A resource can't move to another platform, organization, cloud account, project, or region. Agents, skills, tunnels, and the other resources inside a workspace can't move to another workspace.
Recreate the resource in the new location, or remove it with `terraform state rm` and import one that already exists there.
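
The remove-and-import path can also be written in configuration. The sketch below swaps `terraform state rm` for a `removed` block, which needs Terraform 1.7 or later. It assumes that `anthropic_telemetry_destination` supports import. The alias, profile names, resource names, and import ID are hypothetical placeholders.

```terraform
# The organization the resource is leaving (hypothetical profile name).
provider "anthropic" {
  organization_id = "00000000-0000-0000-0000-000000000000"
  profile         = "old-org"
}

# The organization that already has the replacement (hypothetical profile name).
provider "anthropic" {
  alias           = "new"
  organization_id = "11111111-1111-1111-1111-111111111111"
  profile         = "new-org"
}

# Forget the old resource without deleting it. Delete its `resource` block too.
removed {
  from = anthropic_telemetry_destination.old

  lifecycle {
    destroy = false
  }
}

# Adopt the existing resource. The ID is a placeholder: use the format
# that the resource's import documentation gives.
import {
  provider = anthropic.new
  to       = anthropic_telemetry_destination.new
  id       = "REPLACE_WITH_EXISTING_ID"
}
```

Run `terraform plan -generate-config-out=generated.tf` to write the new `resource` block, and review it before you apply. Once that block exists, it selects the provider, so remove `provider` from the `import` block.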

If you change `organization_id` and the credentials to another organization, the run stops with `Resource belongs to another organization`.
The provider can't check this when `organization_id` is `unchecked`, for RBAC groups and their members, or for a resource that an earlier provider version created and nothing has updated since. In those cases, Terraform can plan to create the resource again in the new organization.

### Move a resource out of beta

Telemetry destinations, skills, RBAC groups, and RBAC group members can switch from the beta type to the type without `beta_`. To switch types and keep the resource, use Terraform 1.8 or later and follow these steps:

1. Upgrade the provider and make any edits that its changelog lists.
2. Change the type in the `resource` block and in every reference to it.
3. Remove the `betas` argument, if the block sets it.
4. Add a `moved` block. Without one, Terraform tries to destroy the resource and create another.
5. Check that the plan has nothing to add, change, or destroy, and apply it before you make any other change. The one exception: if the configuration marks one of the resource's values as sensitive, the plan shows an update that changes nothing.

```terraform
moved {
  from = anthropic_beta_telemetry_destination.example
  to   = anthropic_telemetry_destination.example
}
```

Terraform doesn't carry `sensitive` marks across a change of type. Until you apply the move, a plan that changes or destroys the resource shows the old value unredacted.

For a data source, change the type and remove `betas`. A `moved` block can't move a resource back to the beta type.

<!-- schema generated by tfplugindocs -->
## Schema

### Optional

- `api_key` (String, Sensitive) An API key or Admin API key. Can also be set with the `ANTHROPIC_API_KEY` environment variable (`ANTHROPIC_AWS_API_KEY` when `platform` is `aws`). Not available when `platform` is `google_cloud` or `bedrock`. Conflicts with `auth_token` and `profile`.
- `auth_token` (String, Sensitive) A bearer token, a Google access token when `platform` is `google_cloud`, or an API key when `platform` is `aws`. Can also be set with the `ANTHROPIC_AUTH_TOKEN` environment variable when `platform` is `anthropic`. Not available when `platform` is `bedrock`. Conflicts with `api_key` and `profile`.
- `aws_account_id` (String) The ID of the AWS account to manage. Required when `platform` is `aws` or `bedrock`. The provider stops if the credentials belong to another account. Set to `unchecked` to skip the check. When `platform` is `aws`, an API key requires `unchecked`.
- `aws_profile` (String) The AWS profile to sign requests with when `platform` is `aws` or `bedrock`. Defaults to the AWS default credential chain.
- `aws_region` (String) The AWS region of the workspace, or of Amazon Bedrock. Required when `platform` is `aws` or `bedrock`.
- `base_url` (String) The API base URL. Can also be set with the `ANTHROPIC_BASE_URL` environment variable. Conflicts with `profile`. Applies only when `platform` is `anthropic`.
- `betas` (List of String) Values to send in the `anthropic-beta` header for every resource and data source that has a `betas` attribute, in addition to that attribute's values.
- `google_cloud_location` (String) The Google Cloud location when `platform` is `google_cloud`. Defaults to `global`.
- `google_cloud_project` (String) The Google Cloud project ID. Required when `platform` is `google_cloud`.
- `organization_id` (String) The UUID of the organization to manage, shown in the Claude Console settings and by `ant auth status`. Required when `platform` is `anthropic` and not allowed otherwise. The provider stops if the credentials belong to another organization. Set to `unchecked` to skip the check.
- `platform` (String) Where to manage resources: `anthropic` (the default), `aws` for Claude Platform on AWS, `google_cloud` for Claude Models on Google Cloud (Anthropic managed), or `bedrock` for Amazon Bedrock.
- `profile` (String) The name of an `ant` CLI or workload identity federation profile. The block uses this profile and ignores `ANTHROPIC_API_KEY` and `ANTHROPIC_AUTH_TOKEN`. Conflicts with `api_key`, `auth_token`, and `base_url`. Applies only when `platform` is `anthropic`.
- `workspace_id` (String) The `wrkspc_...` ID of the workspace to manage. Required when `platform` is `aws` or `google_cloud`. An API key that isn't scoped to a workspace acts in this workspace. The provider stops if the credentials are for another workspace. Omit it for any other organization-level credential. When `platform` is `bedrock`, the Amazon Bedrock project ID instead: a `proj_...` ID, or `default` (used when unset). The provider doesn't check that the project exists.
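
Some of these arguments constrain each other. For example, an API key on `aws` requires `aws_account_id = "unchecked"`. A minimal sketch of that combination, assuming Terraform 1.10 or later for ephemeral variables. The variable name is hypothetical.

```terraform
# Hypothetical variable name. Kept out of state and saved plans.
variable "anthropic_aws_api_key" {
  type      = string
  sensitive = true
  ephemeral = true
}

provider "anthropic" {
  platform     = "aws"
  aws_region   = "us-east-1"
  workspace_id = "wrkspc_01..."
  api_key      = var.anthropic_aws_api_key

  # Required with an API key on `aws`. The account check is skipped.
  aws_account_id = "unchecked"
}
```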
